# Valuation Reviewer: managed-agent template

## Overview

Ingests general partner (GP) valuation packages, runs the valuation template, and stages limited partner (LP) reporting. It shares its source with the [`valuation-reviewer`](../../plugins/agent-plugins/valuation-reviewer) Cowork plugin; this directory is the Managed Agent cookbook for `POST /v1/agents`.

## Deploy

```bash
export ANTHROPIC_API_KEY=sk-ant-...
export PORTFOLIO_MCP_URL=...
# Run from this directory: the script path is relative to it.
../../scripts/deploy-managed-agent.sh valuation-reviewer
```

## Steering events

See [`steering-examples.json`](./steering-examples.json) for example steering events.

## Security & handoffs

GP-provided valuation packages are untrusted, so the agent is split into three isolated tiers:

| Tier | Touches untrusted docs? | Tools | Connectors |
|---|---|---|---|
| **`package-reader`** | **Yes** | `Read`, `Grep` only | None |
| `valuation-runner` / Orchestrator | No | `Read`, `Grep`, `Glob`, `Agent` | portfolio (read-only) |
| **`publisher`** (Write-holder) | No | `Read`, `Write`, `Edit` | None |
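
The table encodes two invariants: the tier that touches untrusted docs gets only `Read` and `Grep` with no connectors, and `publisher` is the only tier that can write. A minimal sketch of checking both, assuming a hypothetical `TIERS` dict and `isolation_violations` helper (neither is the template's real config format):

```python
# Hypothetical layout; the values are transcribed from the tier table.
TIERS = {
    "package-reader": {
        "untrusted": True,
        "tools": {"Read", "Grep"},
        "connectors": set(),
    },
    "valuation-runner": {
        "untrusted": False,
        "tools": {"Read", "Grep", "Glob", "Agent"},
        "connectors": {"portfolio"},
    },
    "publisher": {
        "untrusted": False,
        "tools": {"Read", "Write", "Edit"},
        "connectors": set(),
    },
}

READER_TOOLS = {"Read", "Grep"}
WRITE_TOOLS = {"Write", "Edit"}


def isolation_violations(tiers: dict) -> list:
    """Hypothetical helper: list every way `tiers` breaks the isolation rules."""
    problems = []
    for name, tier in tiers.items():
        if not tier["untrusted"]:
            continue
        # A tier exposed to untrusted docs may only read and search.
        if tier["tools"] - READER_TOOLS:
            problems.append(f"{name}: tools beyond Read/Grep")
        if tier["connectors"]:
            problems.append(f"{name}: has connectors")
    # publisher must be the sole holder of any write-capable tool.
    writers = sorted(n for n, t in tiers.items() if t["tools"] & WRITE_TOOLS)
    if writers != ["publisher"]:
        problems.append(f"unexpected write-holders: {writers}")
    return problems


print(isolation_violations(TIERS))  # []
```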

`package-reader` returns length-capped, schema-validated JSON. `publisher` produces `./out/lp-pack-<fund>.xlsx`.

**Handoff:** to feed flagged portfolio companies (portcos) into GL Reconciler, emit a `handoff_request` for `gl-reconciler`; `scripts/orchestrate.py` routes it.

**Not guaranteed:** LP reports require IR and CCO sign-off outside this agent.
